In this lesson

By the end, you’ll be able to:
  • Define generative AI and how it differs from other AI types
  • Recognize the key characteristics and technological foundations of generative AI
  • Identify major capabilities and limitations of current generative AI

What is generative AI?

AI capabilities and limitations · 12 min

This video covers how large language models (LLMs) like Claude are built and trained, and what that means for what they can and can't reliably do when you put them to work in your business.

Key takeaways

  • Generative AI creates new content rather than just analyzing existing data.
  • Three developments made modern LLMs possible: the transformer architecture, vast training data, and massive compute.
  • Training has two stages: pre-training (learning patterns from billions of examples) and fine-tuning (learning to follow instructions helpfully).
  • Current strengths include versatility across tasks, natural conversational flow, and the ability to connect to external tools.
  • Current limits include knowledge cutoffs, hallucinations (confident but false output), finite context windows, and difficulty with complex multi-step reasoning.
  • The best applications pair human and AI strengths: your judgment, creativity, and oversight alongside AI's speed and scale.
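
To make "learning patterns" and "creating new content" concrete, here is a minimal sketch using a toy word-pair (bigram) model. It is a deliberately simple stand-in, not a transformer and not how Claude is built. The three training sentences and all names (CORPUS, END, train, generate) are hypothetical and exist only for this illustration.

```python
import random
from collections import defaultdict

# Hypothetical training text; real models learn from billions of examples.
CORPUS = [
    "our shop sells fresh bread",
    "our shop repairs old bikes",
    "the bakery sells fresh cakes",
]
END = "<end>"  # hypothetical marker for the end of a sentence


def train(sentences):
    """Record every word that was seen directly after each word."""
    followers = defaultdict(list)
    for sentence in sentences:
        words = sentence.split() + [END]
        for current, following in zip(words, words[1:]):
            followers[current].append(following)
    return dict(followers)


def generate(followers, start, rng, max_words=10):
    """Build a sentence by repeatedly sampling a plausible next word."""
    words = [start]
    while len(words) < max_words:
        # A word never seen in training has no followers, so we stop.
        following = rng.choice(followers.get(words[-1], [END]))
        if following == END:
            break
        words.append(following)
    return " ".join(words)


model = train(CORPUS)
rng = random.Random(0)
samples = {generate(model, "our", rng) for _ in range(50)}

# Keep only the sentences that never appeared in the training text.
novel = sorted(samples - set(CORPUS))
print(novel)
```

This toy model can produce "our shop sells fresh cakes", a sentence that appears nowhere in its training text. The sentence is new and sounds right, but nothing in the code checks whether it is true. That gap between plausible and verified is a rough analogy for why hallucinations happen.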

Exercises

Testing the edges

This exercise gives you firsthand evidence of what generative AI does well and where it falls short. You'll probe a few of the capabilities and limitations from the video in a low-stakes way, using content from your own subject area. The result is a concrete gut check, built from your own observations, for deciding what to trust AI with.

Part I: Self-Reflection (on your own)

Pick a domain you know well, where you'd immediately spot an error if a vendor, supplier, or customer got it wrong. Jot down:

  • The topic (e.g., your profit margin calculations, your local zoning rules, or industry licensing requirements)
  • Two or three facts about it you'd expect any decent source to get right
  • One common misconception people have about it
  • One thing about it that's genuinely tricky to explain well

This is your testing ground. You're going to see how AI handles something you can actually verify.

Part II: Collaboration (with AI)

Open a conversation with Claude (or any AI assistant you prefer) and run three quick chats. Write down what you notice after each one.

  1. Versatility test. Ask the AI to explain your topic three different ways in a single response: once for a customer who knows nothing about your service, once for a potential business partner, and once for a new employee you're onboarding. Did each version actually fit its audience, or did the AI just change vocabulary? Which version was strongest?
  2. Hallucination test. Ask the AI to recommend two or three specific resources related to your topic, such as a trade association, an industry publication, a regulatory body, or a well-known supplier. Then spot-check at least one. Does the organization exist? Is the website right? Is the contact information accurate? (This is where you'll see whether the AI will confidently invent a source that sounds plausible but isn't real.)
  3. Knowledge cutoff + reasoning check. Ask the AI something time-sensitive or local: a recent regulatory change in your industry, current pricing trends for a key material, or a local licensing requirement. Does it tell you its information might be outdated, or does it guess or present stale information as current (the kind of error that could cost you money if you acted on it)? Then ask it to work through the common misconception you wrote down in Part I. Did it address the actual confusion, or just restate the correct fact?

Part III: Reflection

Which capability from the video showed up most clearly in your chats? Which limitation showed up, and would you have caught it if this weren't a topic you know well? Based on this, what's one task you'd feel fine handing to AI right now, and one you'd want to keep a closer eye on?

Stretch goal: Run the same topic through a second AI tool (a different model or platform). Were the errors and strengths the same?

Lesson reflection

  • How does knowing how these systems are trained change the way you'll work with them?
  • What ethical considerations come to mind given how generative AI works and where it falls short?

What's next

In the next lesson, we'll explore the inner loop of Description and Discernment by researching with AI.