In this lesson

By the end, you'll be able to:
  • Define what AI Fluency means and why it matters for small business owners
  • Articulate your values, goals, and constraints for more effective AI collaboration
  • Identify your objectives for integrating AI tools and capabilities into your business operations

Welcome to AI Fluency for small business owners

AI Fluency for small businesses · 4 min

Summary

This video introduces the course, explains why AI Fluency matters for small business owners, and previews what you'll learn.

Key takeaways

  • AI Fluency is the ability to use AI in ways that are efficient, effective, ethical, and safe.
  • The 4D Framework (Delegation, Description, Discernment, Diligence) is the foundation of AI Fluency.
  • The Delegation-Diligence loop guides responsible choices about when and how to use AI.
  • The Description-Discernment loop drives higher-quality outputs through back-and-forth collaboration.
  • Every efficiency gain should translate into better customer service and more time for high-value work.

Exercises

Getting access to a language model

You'll need access to a language model. Allow 5–10 minutes for setup.

Throughout this course, you'll practice what you're learning by working directly with a language model. While our examples feature Claude (Anthropic's AI assistant), you're welcome to work with any language model you prefer. The principles and skills we'll explore apply across different AI systems.

Getting started is simple and free:

  • To use Claude, visit claude.ai and create a free account
  • No paid subscription is required to complete the course activities
  • You can also use another AI chatbot if you prefer

New to Claude? No worries! Each exercise includes clear guidance to help you get started.

Lesson reflection

  • Did the AI conversation surface anything new about your business?
  • Which parts of your operations stand to benefit most from AI collaboration?
  • What values or standards should guide how you use AI in your business?

What's next

In the next lesson, you'll learn the 4D Framework: the four competencies at the heart of effective AI collaboration.