You've reached the final quiz for AI Fluency for Small Businesses. Its 7 questions revisit the 4D Framework and its loops; how the course applies them to research, business data, and everyday workflows; and the course's guidance on AI use policies. A score of 80% or higher passes. Once you pass, your completion badge is added to your account, where you can view it and share a verifiable link.
Course quiz
Quiz, 5 min