In this lesson

By the end, you’ll be able to:
  • Use Description skills to craft effective prompts that direct AI to gather and synthesize information relevant to your small business
  • Use Discernment skills to evaluate AI-generated research for accuracy, relevance, and appropriateness before acting on it

The Description-Discernment Loop

Refining with AI · 7 min

Mak, CEO of MAKS Enterprises TIPM Rebuilders, demonstrates the Description-Discernment loop, showing how he applied his domain expertise and judgment while working with AI.

The Description ↔ Discernment loop

Fluent AI use happens in a tight loop: you describe what you want, the model responds, you discern what's useful, and you describe again, more precisely this time. Delegation sets the stage before the loop begins; Diligence closes out the work when it ends.

  • Delegation: Decide what's worth handing to AI in the first place.
  • Diligence: Verify, attribute, and own the final product.
  • Description: Communicate the vision so the model can act on it.
  • Discernment: Judge what came back, and feed that judgment forward.

The Loop (Prompt ↔ Refine)

  • Description: Tell it what good looks like. Clear, specific, well-structured prompting that translates a creative vision into terms the model can act on.
  • Discernment: Judge what came back. Critical evaluation of the output (quality, relevance, bias) and of the collaboration itself, so the next prompt is sharper.
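
If it helps to see the loop written out step by step, here is a minimal sketch in Python. Every name in it (refine, ask_model, discern, max_rounds, and the two stand-in functions) is hypothetical. It assumes your Discernment can be expressed as a list of gaps, and it uses a fake model that simply echoes the prompt instead of calling a real AI service.

```python
from typing import Callable


def refine(
    prompt: str,
    ask_model: Callable[[str], str],
    discern: Callable[[str], list[str]],
    max_rounds: int = 3,  # assumed limit, so the loop always ends
) -> tuple[str, list[str]]:
    """Describe, get a response, discern, then describe again (hypothetical helper)."""
    response, gaps = "", []
    for _ in range(max_rounds):
        response = ask_model(prompt)  # Description: send the current prompt
        gaps = discern(response)      # Discernment: list what is still missing
        if not gaps:
            break
        # Feed the judgment forward by adding the gaps to the next prompt.
        prompt += "\nPlease also address: " + "; ".join(gaps)
    return response, gaps


def fake_model(prompt: str) -> str:
    # Hypothetical stand-in for an AI assistant: it only echoes the prompt.
    return "Notes on: " + prompt


def my_review(response: str) -> list[str]:
    # Hypothetical stand-in for your judgment: report topics the response omits.
    wanted = ["deadlines", "businesses of my size"]
    return [topic for topic in wanted if topic not in response]


final, remaining = refine(
    "Summarize local zoning rules for a repair shop.", fake_model, my_review
)
print(remaining)  # []
```

In practice the review step is you, not a keyword check. Notice that the function also returns any gaps left when the rounds run out, so the final call stays in your hands.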

Key takeaways

  • Effective Description provides context: explain what your business does, what you're trying to accomplish, and what you specifically need to know.
  • Discernment isn't optional: flag specific claims — regulations, pricing data, deadlines — for verification against primary sources.
  • The loop is iterative: use what you learn from each response to refine your next prompt.
  • AI accelerates research but doesn't replace expertise: you're still the decision-maker applying your own business judgment.

Exercises

Policy and legislation tracking

Practice using Description and Discernment to research regulations, compliance requirements, or industry trends relevant to your small business.

Part I: Self-Reflection

Choose a regulatory or industry area relevant to your business (local zoning laws, licensing requirements, tax changes, labor regulations, industry-specific compliance, etc.) and identify:

  • The specific regulation, policy, or trend you want to understand
  • Your business context — what you sell or provide, where you operate, who your customers are, and why this topic matters to your operations
  • What you need to know — impact on your business model, compliance steps, deadlines, cost implications, or competitive considerations
  • The time frame and geographic scope: local, state, or federal? Only changes from the past year?
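
One way to keep these four items together is to treat them as the fields of a reusable prompt template. The sketch here is only an illustration: the build_prompt function, its wording, and the bakery details are all assumptions, so swap in your own business and phrasing.

```python
def build_prompt(topic: str, business: str, questions: list[str], scope: str) -> str:
    """Combine the four self-reflection items into one prompt (hypothetical helper)."""
    lines = [
        f"Topic: {topic}",
        f"My business: {business}",
        f"Scope: {scope}",
        "What I need to know:",
    ]
    # One line per question keeps each request specific.
    lines += [f"- {question}" for question in questions]
    # Assumed closing request: named sources make later verification easier.
    lines.append("Name the official source for each fee, deadline, or threshold.")
    return "\n".join(lines)


# Hypothetical example business, for illustration only.
prompt = build_prompt(
    topic="Food labeling requirements",
    business="A five-person bakery selling packaged goods at local markets",
    questions=["Which compliance steps apply to me?", "What will they cost?"],
    scope="State and local rules, changes in the past year",
)
print(prompt)
```

The same template works on paper: if one of the fields is hard to fill in, that is probably the context your prompt is still missing.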

Part II: Collaboration

Using the context you identified above, craft a detailed prompt and share it with AI. Then review the response and apply Discernment:

  • Identify at least two claims that need verification against official sources (government websites, regulatory bodies, industry associations)
  • Note any missing perspectives — for example, did it address how the regulation affects businesses of your size specifically?
  • Flag any information that seems outdated, is overly general, or conflates rules from different jurisdictions
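
For the first step, a rough first pass is to pull out every sentence that contains a specific number, since fees, rates, and deadlines are the claims most worth checking. This is a minimal sketch using simple pattern matching. The flag_claims function, the patterns, and the sample text (including its figures) are invented for illustration, and the patterns assume US dollar amounts and English text.

```python
import re

# Assumed patterns for the kinds of specifics worth verifying.
PATTERNS = {
    "amount": r"\$\d[\d,]*(?:\.\d+)?",
    "percentage": r"\d+(?:\.\d+)?%",
    "deadline": r"\b\d+\s+(?:days?|weeks?|months?)\b",
    "year": r"\b(?:19|20)\d{2}\b",
}


def flag_claims(text: str) -> list[tuple[str, list[str]]]:
    """Return each sentence that matches a pattern, with the kinds it matched."""
    flagged = []
    # Naive sentence split: break on whitespace that follows ., !, or ?.
    for sentence in re.split(r"(?<=[.!?])\s+", text.strip()):
        kinds = [name for name, pattern in PATTERNS.items()
                 if re.search(pattern, sentence)]
        if kinds:
            flagged.append((sentence, kinds))
    return flagged


# Hypothetical AI response; the figures are made up.
sample = "The permit fee is $150. Renewals are due within 30 days. Rules vary by city."
for sentence, kinds in flag_claims(sample):
    print(kinds, sentence)
# ['amount'] The permit fee is $150.
# ['deadline'] Renewals are due within 30 days.
```

A filter like this only builds your checklist. It can't tell whether a claim is true, and it won't catch missing perspectives or mixed-up jurisdictions, which still take your own reading.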

Part III: Reflection

Did your initial prompt give AI enough context to be useful? What would you revise for a second attempt? What verification steps would you take before relying on this information to make a business decision?

Stretch goal: Ask AI to track down the original source for one key regulatory claim in its summary (a specific fee, deadline, or threshold), then verify it yourself. Compare the summary with the source to see how accurately the AI represented it.

Lesson reflection

  • How did providing your business context change the quality of AI's research output compared with what a generic query would return?
  • What verification habits will you build into your workflow when using AI for research?

What's next

In the next lesson, we'll explore the outer loop of Delegation and Diligence by analyzing data with AI.