In this lesson

By the end, you’ll be able to:
  • Apply all four dimensions of the 4D Framework together to build a repeatable, AI-augmented workflow
  • Identify which repetitive business tasks are good candidates for AI automation and which should remain human-led
  • Construct clear Product, Process, and Performance Descriptions to guide an AI-powered workflow
  • Plan for Creation, Deployment, and Transparency Diligence when automating business processes

Tying it all together

Tying it all together · 10 min

This video brings together all four dimensions of the 4D Framework (Delegation, Description, Discernment, and Diligence) to build a practical automated workflow for common small business tasks.

Key takeaways

  • Start with Problem Awareness: analyze your actual workload. What are customers asking, and what patterns repeat?
  • Task Delegation means asking "should AI do this?", not just "can it?" Documented FAQs are strong candidates; complaints and judgment calls stay with a human.
  • Build with rich Description: define what the system produces (Product), the step-by-step logic it follows (Process), and its tone, boundaries, and behavior rules (Performance).
  • Practice Discernment by testing iteratively with real examples: real-world testing reveals gaps your descriptions miss.
  • Practice Diligence: review outputs before they reach customers, be honest about AI's role, and provide a clear path to a human.
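
To see how these takeaways might fit together, here is a minimal sketch of a customer-inquiry workflow. It swaps in simple keyword matching where a real system would call an AI model, so treat it as an illustration of the logic rather than the workflow from the video. The FAQ answers, escalation words, disclosure text, sample messages, and all names (`triage`, `Decision`, `find_gaps`) are hypothetical.

```python
from dataclasses import dataclass
from typing import Optional

# Delegation (hypothetical content): only documented answers are automated.
FAQS = {
    "hours": "We are open 9am to 5pm, Monday through Friday.",
    "return": "Unused items can be returned within 30 days.",
}

# Performance (assumed rules): words that always route to a person,
# plus a disclosure that names AI's role and offers a path to a human.
ESCALATE = ("complaint", "refund", "broken", "human")
DISCLOSURE = "Drafted with AI assistance. Reply HUMAN to reach a person."


@dataclass
class Decision:
    """Product: a route, plus a draft reply when one is appropriate."""
    route: str  # "draft_for_review" or "human"
    draft: Optional[str] = None


def triage(message: str) -> Decision:
    """Process: escalate first, then try FAQs, otherwise default to a human."""
    text = message.lower()
    if any(word in text for word in ESCALATE):
        return Decision("human")
    for keyword, answer in FAQS.items():
        if keyword in text:
            # Diligence: this is a draft to review, not an automatic send.
            return Decision("draft_for_review", f"{answer}\n\n{DISCLOSURE}")
    return Decision("human")


def find_gaps(cases):
    """Discernment: list messages whose route differs from what we expected."""
    return [msg for msg, expected in cases if triage(msg).route != expected]


# Hypothetical samples; in practice, use messages from your own inbox.
CASES = [
    ("What are your hours?", "draft_for_review"),
    ("My order arrived broken.", "human"),
    ("When do you close on Friday?", "draft_for_review"),
]

print(find_gaps(CASES))  # ['When do you close on Friday?']
```

The third message is really a question about hours, but the rules miss it because the customer never uses that word. That is the kind of gap testing is meant to surface. Sending anything unrecognized to a human keeps the cost of such a miss low.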

Exercises

Mapping automation opportunities

Identify which repetitive tasks in your business are good candidates for AI automation.

Part I: Audit your repetitive tasks

Think about your past week of work. List 5–10 tasks that felt repetitive or time-consuming, such as responding to customer inquiries, updating social media, generating invoices, following up with leads, or compiling reports. For each task, note:

  • How often does this task occur? (Daily, weekly, monthly)
  • How long does it take each time?
  • Is the response or process mostly standardized, or does it vary significantly case to case?
  • What's the consequence if this task is done imperfectly?
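
Frequency and duration are easier to compare once they share a unit. The sketch below converts them into hours per month, assuming roughly 21 working days and 4 weeks in a month. The task entries, their numbers, and the names `Task` and `hours_per_month` are hypothetical; a spreadsheet would do the same job.

```python
from dataclasses import dataclass

# Assumption: about 21 working days and 4 weeks per month.
OCCURRENCES_PER_MONTH = {"daily": 21, "weekly": 4, "monthly": 1}


@dataclass
class Task:
    """One row of the audit, mirroring the four questions (hypothetical)."""
    name: str
    frequency: str      # "daily", "weekly", or "monthly"
    minutes: int        # time taken each time
    standardized: bool  # True if the process rarely varies
    consequence: str    # "low", "medium", or "high" if done imperfectly


def hours_per_month(task: Task) -> float:
    """Occurrences per month times minutes each, converted to hours."""
    return OCCURRENCES_PER_MONTH[task.frequency] * task.minutes / 60


# Made-up entries for illustration only.
audit = [
    Task("Compile reports", "monthly", 90, True, "medium"),
    Task("Answer customer inquiries", "daily", 20, True, "low"),
    Task("Generate invoices", "weekly", 30, True, "medium"),
]

# Show the most time-consuming tasks first.
for task in sorted(audit, key=hours_per_month, reverse=True):
    print(f"{task.name}: {hours_per_month(task):.1f} h/month")
# Answer customer inquiries: 7.0 h/month
# Generate invoices: 2.0 h/month
# Compile reports: 1.5 h/month
```

With these made-up numbers, a 20-minute daily task costs several times more each month than a 90-minute monthly one.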

Part II: Categorize by AI-appropriateness

Sort your tasks into three categories:

  • AI can handle: standardized responses, documented information, and clear repeatable processes (e.g., answering FAQs about hours, return policy, or service offerings).
  • AI can assist, human decides: tasks where AI can draft, prepare, or organize, but a human reviews before anything is sent (e.g., drafting personalized follow-up emails or summarizing customer feedback).
  • Human should handle: high-stakes decisions, emotionally sensitive situations, or complex judgment (e.g., resolving a complaint, negotiating a contract, or handling a service failure).
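
One way to keep the sorting consistent is to write your criteria down as explicit rules. This is a rough sketch, assuming each task can be described by whether it is standardized, how costly an error would be, and whether it is emotionally sensitive. The `categorize` function, its inputs, and the cutoffs are hypothetical, and your own judgment should override them.

```python
def categorize(standardized: bool, consequence: str, sensitive: bool) -> str:
    """Sort a task into one of the three categories (hypothetical rules).

    consequence is assumed to be "low", "medium", or "high".
    """
    # Check the human-only conditions first so they always win.
    if sensitive or consequence == "high":
        return "Human should handle"
    # Assumption: full automation requires a standard process and low stakes.
    if standardized and consequence == "low":
        return "AI can handle"
    # Everything in between gets an AI draft and a human decision.
    return "AI can assist, human decides"


print(categorize(True, "low", False))      # AI can handle
print(categorize(False, "medium", False))  # AI can assist, human decides
print(categorize(False, "medium", True))   # Human should handle
```

The three calls could stand for an FAQ about hours, a personalized follow-up email, and a complaint. The order of the checks matters: a task that is routine but high-stakes still goes to a person.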

Part III: Prioritize

From your "AI can handle" and "AI can assist" categories, choose the one task that would save you the most time if automated. Write a sentence explaining why it is your top priority, considering time saved, frequency, and how straightforward the automation would be.
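
If several tasks look close, a simple score can help break the tie. The sketch below estimates hours saved per month (which already reflects frequency) and divides by setup effort. The scoring formula, the share of time saved per category, the 1-to-3 effort scale, and the sample tasks are all assumptions for illustration.

```python
# Assumption: share of the task's time that automation would save.
# "assist" saves less because a human still reviews each output.
SHARE_SAVED = {"handle": 0.8, "assist": 0.5}


def priority(task: dict) -> float:
    """Hypothetical score: estimated hours saved per unit of setup effort."""
    return task["hours"] * SHARE_SAVED[task["category"]] / task["effort"]


def top_priority(tasks: list) -> dict:
    """Drop human-only tasks, then return the highest-scoring candidate."""
    candidates = [t for t in tasks if t["category"] in SHARE_SAVED]
    return max(candidates, key=priority)


# Made-up data: hours per month, and effort from 1 (easy) to 3 (hard).
tasks = [
    {"name": "Answer FAQs", "category": "handle", "hours": 7, "effort": 1},
    {"name": "Follow-up emails", "category": "assist", "hours": 8, "effort": 2},
    {"name": "Resolve complaints", "category": "human", "hours": 10, "effort": 3},
]

print(top_priority(tasks)["name"])  # Answer FAQs
```

Complaints take the most hours in this example but are never scored, because deciding whether AI should do a task comes before estimating how much time it would save.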

Reflection:

  • What criteria helped you decide which category each task belongs in?
  • Were you surprised by how many (or how few) tasks felt appropriate for automation?
  • Did the potential consequences of errors influence your categorization? How?

Lesson reflection

  • How did using all four dimensions together change your approach compared to earlier lessons?
  • Was describing an automation precisely enough for AI to execute easier or harder than you expected?
  • After the Description and Diligence exercises, is your Exercise 1 task still the right one to automate first?
  • How has your thinking about efficiency versus personal customer relationships evolved?

What's next

In the next lesson, we'll discuss strategies for integrating AI into your business thoughtfully and sustainably, including how to build an AI use policy for your team and how to manage concerns about AI dependency.