In this lesson

By the end, you’ll be able to:
  • Articulate privacy concerns and evaluate AI tools based on their data handling policies
  • Practice data hygiene strategies for safely working with sensitive business information

The Delegation-Diligence Loop

Transparent AI use · 7 min

A real example of the Delegation-Diligence loop in practice: deciding what to hand off to AI and how to be transparent with customers about AI use.

The Delegation ↔ Diligence loop

Delegation and Diligence form the outer loop that frames every AI interaction: you decide upfront what's right to hand off (the right task, the right tool, the right data), and afterward you take responsibility for what comes back. Description and Discernment do the work in between.

  • Description: Communicate the vision so the model can act on it.
  • Discernment: Judge what came back, and feed that judgment forward.
  • Delegation: Decide what's worth handing to AI in the first place.
  • Diligence: Verify, attribute, and own the final product.

Hand off: Decide what's right to hand off. Be thoughtful upfront: what's the right task, the right tool, and the right data to bring to AI, and what should stay with you?

Validate: Own what comes back. Ask yourself: did AI get this right, and am I owning the result? Verify against what you know, be transparent about AI's role, and stand behind the output.
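
One way to verify against what you know is to recompute a few figures yourself and compare them with what the AI reported. Here is a minimal sketch, assuming the AI's answer contains numbers you can also derive from your own records. The function name `check_claims`, the 1% tolerance, and all sample figures are made up for illustration.

```python
import math


def check_claims(claimed, known, rel_tol=0.01):
    """Hypothetical helper: list the AI-reported figures that need a second look."""
    flagged = []
    for name, ai_value in claimed.items():
        own_value = known.get(name)
        # Flag figures you have no record of, and figures outside the
        # tolerance (1% is an assumption; pick what suits your data).
        if own_value is None or not math.isclose(ai_value, own_value, rel_tol=rel_tol):
            flagged.append((name, ai_value, own_value))
    return flagged


# Made-up sample data standing in for your own records.
monthly_sales = [1200.0, 950.0, 1100.0]
known = {
    "total": sum(monthly_sales),
    "average": sum(monthly_sales) / len(monthly_sales),
}

# Made-up figures standing in for an AI-written summary.
claimed = {"total": 3250.0, "average": 1150.0}

flagged = check_claims(claimed, known)
for name, ai_value, own_value in flagged:
    print(f"Recheck {name}: AI said {ai_value}, your records say {own_value}")
```

With these sample figures the total matches and the average is flagged. A check like this only catches wrong numbers; judging whether the AI's interpretation makes sense is still up to you.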

Key takeaways

  • AI introduces new privacy considerations: some tools use your inputs to train future models.
  • Match the tool to the task: higher-sensitivity data needs stricter privacy settings.
  • Strip what isn't needed: remove identifying details before sharing data with AI.
  • If something goes wrong, act fast: delete the conversation and request data deletion.
  • Build validated approaches, not blind trust: document what works so you can replicate it next time.
  • AI can help even if you're not data-savvy: use it for brainstorming, spreadsheet formulas, and plain-language explanations of your numbers.
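
Matching the tool to the task can be written down as a simple rule, which also makes the decision easy to repeat. The sketch below is one possible version: the three sensitivity levels, the two policy questions, the rule linking them, and the tool names are all assumptions for illustration, and the real answers come from each tool's own data handling policy.

```python
from dataclasses import dataclass
from enum import IntEnum


class Sensitivity(IntEnum):
    # Assumed levels; a higher value means more sensitive data.
    PUBLIC = 1
    INTERNAL = 2
    CONFIDENTIAL = 3


@dataclass(frozen=True)
class Tool:
    name: str
    trains_on_inputs: bool   # Does the policy allow training on your inputs?
    supports_deletion: bool  # Can you request deletion of your data?


def max_sensitivity(tool):
    """Assumed rule: the most sensitive data this tool should receive."""
    if tool.trains_on_inputs:
        return Sensitivity.PUBLIC
    if not tool.supports_deletion:
        return Sensitivity.INTERNAL
    return Sensitivity.CONFIDENTIAL


def allowed_tools(tools, level):
    """Names of the tools whose policy is strict enough for this level of data."""
    return [tool.name for tool in tools if max_sensitivity(tool) >= level]


# Hypothetical tools, not real products.
tools = [
    Tool("Tool A", trains_on_inputs=True, supports_deletion=True),
    Tool("Tool B", trains_on_inputs=False, supports_deletion=False),
    Tool("Tool C", trains_on_inputs=False, supports_deletion=True),
]

print(allowed_tools(tools, Sensitivity.INTERNAL))  # ['Tool B', 'Tool C']
```

Some data, such as payment information, may be best kept out of AI tools regardless of what a rule like this allows.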

Exercises

These three exercises run as a sequence: you'll choose a piece of real business data, prepare it safely for AI, and then evaluate and own what comes back. Together they walk you through one complete Delegation–Diligence loop with your own data.

Decide what to share

This is your Delegation move: deciding what data is appropriate to bring to AI and what stays protected.

  1. Pick one real document from your business that you're already familiar with, such as a sales report, customer feedback summary, or inventory list.

  2. Read through it and mark anything you wouldn't want outside your business: names, contact details, payment information, proprietary pricing.

  3. Make a copy and strip those details: replace names with labels like "Customer A" or "Vendor X," remove exact figures if they're not needed, and delete contact info entirely.

  4. Before opening an AI tool, take a few minutes to write down:

    • What are you trying to accomplish? Be specific: "understand why repeat bookings dropped last quarter" beats "analyze my sales data."
    • What do you already know or suspect from looking at this data yourself? Note 2–3 observations or patterns you've already noticed.
    • What would a useful AI output look like? A summary? Specific trends? A list of anomalies?

    This is your brief. The clearer it is, the easier it will be to evaluate what comes back.
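
For a long document, part of step 3 could be scripted on your own computer. This is a minimal sketch, assuming plain text, US-style phone numbers, and a list of the names you marked in step 2. The function name `strip_details`, both patterns, the "[removed]" marker, and the sample sentence are assumptions for illustration.

```python
import re

# Assumed patterns: common email addresses and US-style phone numbers only.
EMAIL = re.compile(r"[\w.+-]+@[\w-]+(?:\.[\w-]+)+")
PHONE = re.compile(r"\(?\b\d{3}\)?[-.\s]\d{3}[-.\s]\d{4}\b")


def strip_details(text, aliases):
    """Hypothetical helper: remove contact info and swap names for labels."""
    # Remove contact info first, because emails often contain names.
    text = EMAIL.sub("[removed]", text)
    text = PHONE.sub("[removed]", text)
    # Longest names first, so "Dana Reyes" is replaced before "Dana".
    for name in sorted(aliases, key=len, reverse=True):
        label = aliases[name]
        # Match whole names only, ignoring case.
        pattern = rf"(?<!\w){re.escape(name)}(?!\w)"
        text = re.sub(pattern, lambda _match: label, text, flags=re.IGNORECASE)
    return text


# Made-up names and sample text. Keep the alias list private: it reverses the labels.
aliases = {"Dana Reyes": "Customer A", "Dana": "Customer A", "Acme Supply": "Vendor X"}
note = "Dana Reyes (dana@example.com, 555-555-0123) rebooked after Acme Supply shipped late."

cleaned = strip_details(note, aliases)
print(cleaned)
# Customer A ([removed], [removed]) rebooked after Vendor X shipped late.
```

The script only catches what it was told to look for, so it will miss misspelled names, addresses, payment information, and pricing. Read the cleaned copy in full before you share it.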

Lesson reflection

  • How does AI privacy compare to how you already think about your other business software?
  • What's one change you'll make to how you share business data with AI?
  • Which category of sensitive data feels most important to protect, and what's your plan for it?

What's next

In the next lesson, we'll put all four dimensions of the 4D Framework together to automate a full business workflow from start to finish.